---
title: Claude Opus 5
url: https://platform.claude.com/docs/en/models/opus-5/overview
description: "Claude Opus 5 reference: lifecycle status, model IDs on every platform, context window, output limits, pricing, and migration resources. Claude Opus 5 is a legacy model; Claude Opus 5.6 is the current Opus model."
---

**Legacy.** Released July 24, 2026.

Claude Opus 5 is still available, but consider migrating to Claude Opus 5.6. [See Claude Opus 5.6](https://platform.claude.com/docs/en/models/opus-5-6/overview) · [Migrate to Claude Opus 5.6](https://platform.claude.com/docs/en/models/opus-5-6/migration-guide#migrating-from-claude-opus-5)

Model ID: `claude-opus-5`

Context window: 1M tokens · Max output: 128K tokens · Input pricing: $5 / MTok · Output pricing: $25 / MTok

[Announcement](https://www.anthropic.com/news/claude-opus-5)

## How it compares to the current lineup

| Model | Context | Max output | Price / MTok | Thinking | Default effort | Knowledge cutoff |
| :---- | :---- | :---- | :---- | :---- | :---- | :---- |
| [Claude Fable 5.2](https://platform.claude.com/docs/en/models/fable-5-2/overview) | 1M | 128K | $8 / $40 | Adaptive (always on) | `high` | Jun 2026 |
| [Claude Opus 5.6](https://platform.claude.com/docs/en/models/opus-5-6/overview) | 1M | 128K | $4 / $20 | Adaptive (always on) | `medium` | Oct 2026 |
| **Claude Opus 5** (this model) | 1M | 128K | $5 / $25 | Adaptive | `high` | May 2026 |
| [Claude Sonnet 5.6](https://platform.claude.com/docs/en/models/sonnet-5-6/overview) | 1M | 128K | $2 / $10 | Adaptive (always on) | `medium` | Oct 2026 |
| [Claude Haiku 5.5](https://platform.claude.com/docs/en/models/haiku-5-5/overview) | 1M | 128K | From $0.10 / $0.50 | Adaptive | `medium` | Jun 2026 |

* **Context:** On the current tokenizer (introduced with Claude Opus 4.7), 1M tokens is roughly 555K words or 2.5M Unicode characters. Models before Claude Opus 4.7 fit about 750K words in 1M tokens; at that ratio, 200K tokens is roughly 150K words.
* **Max output:** The limit on the synchronous Messages API. On the Message Batches API, Claude Opus 5.5, Claude Opus 5, Claude Sonnet 5.5, Claude Sonnet 5, Claude Haiku 5.5, Claude Opus 4.8, Claude Opus 4.7, Claude Opus 4.6, and Claude Sonnet 4.6 support up to 300K output tokens with the `output-300k-2026-03-24` beta header.
* **Price / MTok:** Base input / output price per million tokens. Batch API requests are 50% off. Prompt cache reads cost 10% of the base input price, with two exceptions: 2.5% on Claude Fable 5.2, Claude Mythos 5.2, Claude Fable 5.1, and Claude Mythos 5.1; and 5% on Claude Opus 5.6, Claude Opus 5.5, Claude Sonnet 5.6, and Claude Sonnet 5.5. See [Pricing](https://platform.claude.com/docs/en/about-claude/pricing) for the full list.
* **Thinking:** Adaptive thinking lets the model decide how much to think, steered by the `effort` parameter. Extended thinking is the manual `budget_tokens` mode on earlier models.
* **Default effort:** The default value of the `effort` parameter on the Claude API. Models without a value don’t support the parameter.
* **Knowledge cutoff:** The reliable knowledge cutoff, meaning the date through which the model’s knowledge is most extensive and reliable.
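
The context and pricing notes reduce to simple arithmetic. The following is a rough sketch that estimates token counts from the words-per-token ratios and derives cache read prices from the base input prices. The numbers come from this page; the function and constant names are hypothetical, and real token counts vary with the text.

```python
from decimal import Decimal

# Approximate words per 1M tokens, as stated in the Context note.
# The keys "current" and "earlier" are hypothetical labels.
WORDS_PER_MTOK = {"current": 555_000, "earlier": 750_000}

# (base input price in USD per MTok, cache read rate as a fraction of it)
CACHE_READ_INPUTS = {
    "Claude Fable 5.2": (Decimal("8"), Decimal("0.025")),
    "Claude Opus 5.6": (Decimal("4"), Decimal("0.05")),
    "Claude Opus 5": (Decimal("5"), Decimal("0.10")),
    "Claude Sonnet 5.6": (Decimal("2"), Decimal("0.05")),
}


def estimate_tokens(words: int, tokenizer: str = "current") -> int:
    """Hypothetical helper: rough token estimate for a word count."""
    return round(words * 1_000_000 / WORDS_PER_MTOK[tokenizer])


def cache_read_price(model: str) -> Decimal:
    """Hypothetical helper: cache read price in USD per MTok."""
    base_input, rate = CACHE_READ_INPUTS[model]
    return base_input * rate


print(estimate_tokens(150_000, "earlier"))  # 200000
print(estimate_tokens(150_000, "current"))  # 270270
print(f"{cache_read_price('Claude Opus 5'):.2f}")  # 0.50
print(f"{cache_read_price('Claude Opus 5.6'):.2f}")  # 0.20
```

By this estimate, the same 150K-word document takes about 35% more tokens on the current tokenizer, so token budgets sized for models before Claude Opus 4.7 may need revisiting.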

## Specifications

### Model IDs

| Platform | Model ID |
| :---- | :---- |
| Claude API | `claude-opus-5` |
| [Amazon Bedrock](https://platform.claude.com/docs/en/build-with-claude/claude-in-amazon-bedrock) | `anthropic.claude-opus-5` |
| [Amazon Bedrock (bedrock-runtime)](https://platform.claude.com/docs/en/build-with-claude/claude-on-amazon-bedrock-legacy) | `global.anthropic.claude-opus-5` |
| [Claude Models on Google Cloud (Google managed)](https://platform.claude.com/docs/en/build-with-claude/claude-models-on-google-cloud/google-managed) | `claude-opus-5` |
| [Microsoft Foundry](https://platform.claude.com/docs/en/build-with-claude/claude-in-microsoft-foundry) | `claude-opus-5` |
| [Claude Platform on AWS](https://platform.claude.com/docs/en/build-with-claude/claude-platform-on-aws) | `claude-opus-5` |
| [Claude Models on Google Cloud (Anthropic managed)](https://platform.claude.com/docs/en/build-with-claude/claude-models-on-google-cloud/anthropic-managed) | `claude-opus-5` |
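
Code that targets more than one platform can keep these IDs in a single lookup. This is a minimal sketch: the model IDs come from the table, while the platform keys and the `model_id_for` helper are hypothetical names chosen for illustration.

```python
# Keys are hypothetical labels; values are the IDs from the table.
OPUS_5_MODEL_IDS = {
    "claude_api": "claude-opus-5",
    "bedrock": "anthropic.claude-opus-5",
    "bedrock_runtime": "global.anthropic.claude-opus-5",
    "google_cloud_google_managed": "claude-opus-5",
    "microsoft_foundry": "claude-opus-5",
    "claude_platform_on_aws": "claude-opus-5",
    "google_cloud_anthropic_managed": "claude-opus-5",
}


def model_id_for(platform: str) -> str:
    """Hypothetical helper: return the Claude Opus 5 ID for a platform key."""
    try:
        return OPUS_5_MODEL_IDS[platform]
    except KeyError:
        # Fail loudly instead of falling back to an ID the platform may reject.
        known = ", ".join(sorted(OPUS_5_MODEL_IDS))
        raise ValueError(
            f"unknown platform {platform!r}; expected one of: {known}"
        ) from None


print(model_id_for("bedrock_runtime"))  # global.anthropic.claude-opus-5
```

Only the two Amazon Bedrock entries add a prefix; every other platform uses the bare `claude-opus-5` ID.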

### Pricing

| Feature | Value |
| :---- | :---- |
| Input | $5 / MTok |
| Output | $25 / MTok |
| [5m cache write](https://platform.claude.com/docs/en/build-with-claude/prompt-caching) | $6.25 / MTok |
| [1h cache write](https://platform.claude.com/docs/en/build-with-claude/prompt-caching) | $10 / MTok |
| [Cache read](https://platform.claude.com/docs/en/build-with-claude/prompt-caching) | $0.50 / MTok |
| [Batch API](https://platform.claude.com/docs/en/build-with-claude/batch-processing) | 50% discount on input and output |

[Full price list](https://platform.claude.com/docs/en/about-claude/pricing)
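
To show how these rates combine, here is a minimal cost sketch. The rates come from the table; the `estimate_cost` function and its parameter names are hypothetical. This page does not say how the batch discount interacts with cache pricing, so the sketch rejects that combination instead of guessing.

```python
from decimal import Decimal

MTOK = Decimal(1_000_000)

# USD per million tokens, from the pricing table.
RATES = {
    "input": Decimal("5"),
    "output": Decimal("25"),
    "cache_write_5m": Decimal("6.25"),
    "cache_write_1h": Decimal("10"),
    "cache_read": Decimal("0.50"),
}


def estimate_cost(
    input_tokens: int = 0,  # uncached input tokens only
    output_tokens: int = 0,
    cache_write_5m: int = 0,
    cache_write_1h: int = 0,
    cache_read: int = 0,
    batch: bool = False,
) -> Decimal:
    """Hypothetical helper: estimated Claude Opus 5 cost in USD."""
    if batch and (cache_write_5m or cache_write_1h or cache_read):
        # Not modeled: see the full price list for batch plus caching.
        raise ValueError("batch pricing with caching is not modeled here")

    base = input_tokens * RATES["input"] + output_tokens * RATES["output"]
    if batch:
        base /= 2  # 50% discount on input and output

    cache = (
        cache_write_5m * RATES["cache_write_5m"]
        + cache_write_1h * RATES["cache_write_1h"]
        + cache_read * RATES["cache_read"]
    )
    return (base + cache) / MTOK


print(f"{estimate_cost(200_000, 10_000):.3f}")  # 1.250
print(f"{estimate_cost(200_000, 10_000, batch=True):.3f}")  # 0.625
```

At these rates, a 5m cache write pays for itself after one read ($6.25 + $0.50 = $6.75 per MTok, versus $10 for sending the same input twice uncached). A 1h write needs two reads ($10 + $1 = $11, versus $15 for three uncached sends).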

### Capabilities

| Feature | Value |
| :---- | :---- |
| [Context window](https://platform.claude.com/docs/en/build-with-claude/context-windows) | 1M tokens |
| Max output | 128K tokens |
| [Max output (Batch API, beta)](https://platform.claude.com/docs/en/build-with-claude/batch-processing#extended-output-beta) | 300K tokens |
| [Thinking](https://platform.claude.com/docs/en/build-with-claude/thinking) | Adaptive |
| [Default effort](https://platform.claude.com/docs/en/build-with-claude/effort) | `high` |
| Input → output | Text and images → text |
| Reliable knowledge cutoff | May 2026 |
| Training data cutoff | May 2026 |
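
One way these capabilities might map onto a synchronous request body is sketched here. The model ID, adaptive thinking, and the `high` default come from the table. The `thinking` and `output_config` field shapes, and reading 128K as 128,000 tokens, are assumptions to confirm against the Thinking and Effort pages; `build_message_body` is a hypothetical helper.

```python
import json

MODEL = "claude-opus-5"
MAX_OUTPUT_SYNC = 128_000  # assumption: 128K read as 128,000 tokens


def build_message_body(prompt: str, max_tokens: int, effort: str = "high") -> dict:
    """Hypothetical helper: build a Messages API body without sending it."""
    if not 1 <= max_tokens <= MAX_OUTPUT_SYNC:
        raise ValueError(f"max_tokens must be between 1 and {MAX_OUTPUT_SYNC}")
    return {
        "model": MODEL,
        "max_tokens": max_tokens,
        # Assumed field shapes; confirm against the API reference.
        "thinking": {"type": "adaptive"},
        "output_config": {"effort": effort},
        "messages": [{"role": "user", "content": prompt}],
    }


print(json.dumps(build_message_body("Summarize this report.", 4_096), indent=2))
```

Checking `max_tokens` locally catches an over-limit value before the request is sent.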

### Availability

| Feature | Value |
| :---- | :---- |
| [Status](https://platform.claude.com/docs/en/about-claude/model-deprecations) | Active (legacy) |
| Released | July 24, 2026 |
| Retirement | Not sooner than July 24, 2027 |
| Platforms | Claude API, [Amazon Bedrock](https://platform.claude.com/docs/en/build-with-claude/claude-in-amazon-bedrock), [Amazon Bedrock (bedrock-runtime)](https://platform.claude.com/docs/en/build-with-claude/claude-on-amazon-bedrock-legacy), [Claude Models on Google Cloud (Google managed)](https://platform.claude.com/docs/en/build-with-claude/claude-models-on-google-cloud/google-managed), [Microsoft Foundry](https://platform.claude.com/docs/en/build-with-claude/claude-in-microsoft-foundry), [Claude Platform on AWS](https://platform.claude.com/docs/en/build-with-claude/claude-platform-on-aws), [Claude Models on Google Cloud (Anthropic managed)](https://platform.claude.com/docs/en/build-with-claude/claude-models-on-google-cloud/anthropic-managed) |

## Good to know

* On the [Message Batches API](https://platform.claude.com/docs/en/build-with-claude/batch-processing#extended-output-beta), Claude Opus 5 supports up to 300K output tokens with the `output-300k-2026-03-24` beta header.
* The minimum cacheable prompt length is 512 tokens. See [Prompt caching](https://platform.claude.com/docs/en/build-with-claude/prompt-caching#cache-limitations).
* You can look up model limits and capabilities programmatically with the [Models API](https://platform.claude.com/docs/en/api/models/list).
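
The batch and Models API notes can be sketched as raw HTTP requests, built here but not sent. The beta value and model ID come from this page. The base URL, endpoint paths, header names, batch body shape, and reading 300K as 300,000 tokens are assumptions to confirm against the API reference; the helper names and `custom_id` value are hypothetical.

```python
import json
import urllib.request

BASE_URL = "https://api.anthropic.com"  # assumption
BETA_300K = "output-300k-2026-03-24"
MAX_OUTPUT_BATCH = 300_000  # assumption: 300K read as 300,000 tokens


def common_headers(api_key: str) -> dict:
    # Assumed header names.
    return {"x-api-key": api_key, "anthropic-version": "2026-10-21"}


def build_batch_request(
    api_key: str, prompt: str, max_tokens: int
) -> urllib.request.Request:
    """Hypothetical helper: a one-item batch with the extended output beta."""
    if not 1 <= max_tokens <= MAX_OUTPUT_BATCH:
        raise ValueError(f"max_tokens must be between 1 and {MAX_OUTPUT_BATCH}")
    # Assumed batch body shape: each item wraps a Messages API payload.
    body = {
        "requests": [
            {
                "custom_id": "long-output-1",  # hypothetical ID
                "params": {
                    "model": "claude-opus-5",
                    "max_tokens": max_tokens,
                    "messages": [{"role": "user", "content": prompt}],
                },
            }
        ]
    }
    headers = {
        **common_headers(api_key),
        "content-type": "application/json",
        "anthropic-beta": BETA_300K,  # opts in to the higher output limit
    }
    return urllib.request.Request(
        f"{BASE_URL}/v1/messages/batches",
        data=json.dumps(body).encode("utf-8"),
        headers=headers,
        method="POST",
    )


def build_models_request(api_key: str) -> urllib.request.Request:
    """Hypothetical helper: a request that lists available models."""
    return urllib.request.Request(
        f"{BASE_URL}/v1/models", headers=common_headers(api_key), method="GET"
    )


request = build_batch_request("YOUR_API_KEY", "Write a long report.", 300_000)
print(request.get_method(), request.full_url)
```

To send either request, substitute a real API key and pass the object to `urllib.request.urlopen`.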

## Resources

<CardGroup cols={3}>
  <Card title="Migrate to Claude Opus 5.6" icon="arrows-left-right" href="https://platform.claude.com/docs/en/models/opus-5-6/migration-guide#migrating-from-claude-opus-5">
    What changes when moving from Claude Opus 5 to Claude Opus 5.6.
  </Card>

  <Card title="Claude Opus 5.6" icon="arrow-right" href="https://platform.claude.com/docs/en/models/opus-5-6/overview">
    The current Opus model: overview, specs, and resources.
  </Card>

  <Card title="Prompting Claude Opus 5" icon="lightbulb" href="https://platform.claude.com/docs/en/build-with-claude/prompt-engineering/prompting-claude-opus-5">
    Behavioral differences and prompting patterns specific to Claude Opus 5.
  </Card>
</CardGroup>

## Reference

<CardGroup cols={3}>
  <Card title="System prompt" icon="text" href="https://platform.claude.com/docs/en/release-notes/system-prompts/overview#claude-opus-5">
    The system prompt Claude Opus 5 uses on claude.ai and the Claude apps.
  </Card>

  <Card title="System card" icon="file" href="https://www.anthropic.com/claude-opus-5-system-card">
    Safety evaluations and deployment decisions for Claude Opus 5.
  </Card>

  <Card title="Pricing" icon="coins" href="https://platform.claude.com/docs/en/about-claude/pricing">
    Full price list, including batch discounts and prompt caching rates.
  </Card>

  <Card title="Model IDs and versioning" icon="fingerprint" href="https://platform.claude.com/docs/en/about-claude/models/model-ids-and-versions">
    How model IDs, aliases, and pinned snapshots work.
  </Card>

  <Card title="Model deprecations" icon="clock" href="https://platform.claude.com/docs/en/about-claude/model-deprecations">
    Lifecycle status and retirement commitments for every Claude model.
  </Card>
</CardGroup>